# Connectors

## How tool references work

Plugin files use `~~category` as a placeholder for whatever tool the user connects in that category. For example, `~~literature` might mean PubMed, bioRxiv, or any other literature source with an MCP server.
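
To make the convention concrete, here is a minimal sketch that treats a placeholder as plain text substitution. It is an illustration only: the `resolve_placeholders` helper and the `connected` mapping are hypothetical, and the host application may interpret placeholders differently.

```python
import re


def resolve_placeholders(text: str, connected: dict[str, str]) -> str:
    """Hypothetical helper: swap each `~~category` for its connected tool."""
    if not connected:
        return text
    # Category names can contain spaces, so match known names (longest first)
    # instead of stopping at the first whitespace.
    names = sorted(connected, key=len, reverse=True)
    pattern = re.compile("~~(" + "|".join(map(re.escape, names)) + r")\b")
    # Placeholders with no connected tool do not match and stay unchanged.
    return pattern.sub(lambda m: connected[m.group(1)], text)


step = "Search ~~literature, then check ~~clinical trials."
print(resolve_placeholders(step, {"literature": "bioRxiv"}))
# Search bioRxiv, then check ~~clinical trials.
```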

Plugins are **tool-agnostic**: they describe workflows in terms of categories (literature, clinical trials, chemical database, etc.) rather than specific products. The `.mcp.json` file pre-configures specific MCP servers, but any other MCP server in the same category can take their place.
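
The following sketch shows why swapping a server leaves the workflow unchanged: the workflow asks for a category, and only the configuration names a product. The `mcpServers` layout, server keys, URLs, `CATEGORY_OF` mapping, and `servers_for` helper are all assumptions for illustration, not the contents of this plugin's `.mcp.json`.

```python
import json

# Assumed .mcp.json layout; the keys and URLs are hypothetical.
MCP_JSON = """
{
  "mcpServers": {
    "pubmed": {"type": "http", "url": "https://example.com/pubmed/mcp"},
    "chembl": {"type": "http", "url": "https://example.com/chembl/mcp"}
  }
}
"""

# Hypothetical mapping from server key to category.
CATEGORY_OF = {
    "pubmed": "literature",
    "semantic-scholar": "literature",
    "chembl": "chemical database",
}


def servers_for(category: str, config: dict) -> list[str]:
    """Hypothetical helper: list configured servers that belong to a category."""
    return [name for name in config["mcpServers"] if CATEGORY_OF.get(name) == category]


config = json.loads(MCP_JSON)
before = servers_for("literature", config)

# Replace the pre-configured literature server with another one.
del config["mcpServers"]["pubmed"]
config["mcpServers"]["semantic-scholar"] = {
    "type": "http",
    "url": "https://example.com/semantic-scholar/mcp",
}
after = servers_for("literature", config)

print(before, after)  # ['pubmed'] ['semantic-scholar']
```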

## Connectors for this plugin

| Category | Placeholder | Included servers | Other options |
|----------|-------------|-----------------|---------------|
| Literature | `~~literature` | PubMed, bioRxiv, Consensus | Google Scholar, Semantic Scholar |
| Scientific illustration | `~~scientific illustration` | BioRender | — |
| Clinical trials | `~~clinical trials` | ClinicalTrials.gov | EU Clinical Trials Register |
| Chemical database | `~~chemical database` | ChEMBL | PubChem, DrugBank |
| Drug targets | `~~drug targets` | Open Targets | UniProt, STRING |
| Data repository | `~~data repository` | Synapse | Zenodo, Dryad, Figshare |
| Journal access | `~~journal access` | Wiley Scholar Gateway | Elsevier, Springer Nature |
| AI research | `~~AI research` | Owkin | — |
| Lab platform | `~~lab platform` | Benchling\* | — |

\* Stub entry only: the MCP server URL is not yet configured.
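
One way to use the table is to check which placeholders lack a configured server before running a workflow. This sketch copies the "Included servers" column and the Benchling footnote into data; the `needs_setup` helper is hypothetical, and it assumes every other included server has a working URL.

```python
# Copied from the "Placeholder" and "Included servers" columns.
INCLUDED = {
    "~~literature": ["PubMed", "bioRxiv", "Consensus"],
    "~~scientific illustration": ["BioRender"],
    "~~clinical trials": ["ClinicalTrials.gov"],
    "~~chemical database": ["ChEMBL"],
    "~~drug targets": ["Open Targets"],
    "~~data repository": ["Synapse"],
    "~~journal access": ["Wiley Scholar Gateway"],
    "~~AI research": ["Owkin"],
    "~~lab platform": ["Benchling"],
}

# Footnoted server with no MCP URL yet; all others are assumed to be usable.
UNCONFIGURED = {"Benchling"}


def needs_setup(placeholders: list[str]) -> list[str]:
    """Hypothetical helper: return placeholders with no configured included server."""
    return [p for p in placeholders if not (set(INCLUDED.get(p, [])) - UNCONFIGURED)]


print(needs_setup(["~~literature", "~~lab platform"]))  # ['~~lab platform']
```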
