# Bio-Research Plugin

Connect to preclinical research tools and databases (literature search, genomics analysis, target prioritization) to accelerate early-stage life sciences R&D. Use with [Cowork](https://claude.com/product/cowork) or install directly in Claude Code.

This plugin consolidates 11 MCP server integrations (plus 2 optional binary servers) and 5 analysis skills into a single package for life science researchers.

## What's Included

### MCP Servers (Data Sources & Tools)

> If you see unfamiliar placeholders or need to check which tools are connected, see [CONNECTORS.md](CONNECTORS.md).

| Provider | What It Does | Category/Placeholder |
|----------|-------------|---------------------|
| U.S. National Library of Medicine | Search biomedical literature and research articles | `~~literature` |
| deepsense.ai | Access preprints from bioRxiv and medRxiv | `~~literature` |
| Consensus | Search and synthesize peer-reviewed research with AI | `~~literature` |
| John Wiley & Sons | Access academic research and publications | `~~journal access` |
| Sage Bionetworks | Manage research data collaboratively | `~~data repository` |
| deepsense.ai | Query a database of bioactive, drug-like compounds | `~~chemical database` |
| OpenTargets | Discover and prioritize drug targets | `~~drug targets` |
| deepsense.ai | Query the NIH/NLM clinical trial registry | `~~clinical trials` |
| BioRender | Create scientific illustrations | `~~scientific illustration` |
| Owkin | Apply AI to biology (histopathology and drug discovery) | `~~AI research` |
| Benchling\* | Manage lab data | `~~lab platform` |

### Optional Binary MCP Servers

These require a separate binary download:

- **10X Genomics txg-mcp** (`~~genomics platform`): Cloud analysis data and workflows ([GitHub](https://github.com/10XGenomics/txg-mcp/releases))
- **ToolUniverse** (`~~tool database`): AI tools for scientific discovery from Harvard MIMS ([GitHub](https://github.com/mims-harvard/ToolUniverse/releases))

### Skills (Analysis Workflows)

#### Single-Cell RNA QC
Automated quality control for scRNA-seq data following scverse best practices. Accepts `.h5ad` and `.h5` files, filters cells using median absolute deviation (MAD) thresholds, and produces QC visualizations.
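
To give a feel for MAD-based filtering, here is a minimal sketch that flags cells whose QC metric sits far from the median. The `mad_outliers` helper and the toy counts are illustrative, not the skill's actual code. The 5-MAD cutoff on log-transformed counts is the threshold that the skill's QC guidelines recommend for count depth.

```python
from math import log1p
from statistics import median


def mad_outliers(values: list, n_mads: float = 5.0) -> list:
    """Hypothetical helper: flag values more than n_mads MADs from the median."""
    center = median(values)
    # MAD is the median of the absolute deviations from the median
    mad = median(abs(v - center) for v in values)
    return [abs(v - center) > n_mads * mad for v in values]


# Toy total counts per cell (made up for illustration)
total_counts = [4800, 5000, 5200, 5100, 4900, 150, 30000]

# Log-transform first, since count distributions are right-skewed
flags = mad_outliers([log1p(c) for c in total_counts])
print(flags)  # [False, False, False, False, False, True, True]
```

Because the median and MAD barely move when a few extreme cells are present, the cutoff adapts to each dataset instead of relying on a fixed count threshold.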

#### scvi-tools
Deep learning toolkit for single-cell omics. Covers scVI, scANVI, totalVI, PeakVI, MultiVI, DestVI, veloVI, and sysVI models for integration, batch correction, label transfer, and multi-modal analysis.
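
A batch integration step with scVI might look roughly like this sketch. It assumes `scvi-tools` is installed, raw counts are stored in a layer named `counts`, and batch labels are in an `obs` column named `batch`; those names, the `X_scVI` key, and the `integrate_batches` wrapper are assumptions to adapt to your data.

```python
def integrate_batches(adata, batch_key: str = "batch", counts_layer: str = "counts"):
    """Hypothetical wrapper: store a batch-corrected scVI embedding on an AnnData object."""
    # Imported lazily because scvi-tools pulls in PyTorch
    import scvi

    # Register the raw counts layer and batch column (both names are assumptions)
    scvi.model.SCVI.setup_anndata(adata, layer=counts_layer, batch_key=batch_key)

    # Fit the model with default hyperparameters
    model = scvi.model.SCVI(adata)
    model.train()

    # Keep the latent representation for neighbors, clustering, and UMAP
    adata.obsm["X_scVI"] = model.get_latent_representation()
    return adata
```

For example, `integrate_batches(anndata.read_h5ad("sample.h5ad"))` (with a placeholder file name) returns the same object with the embedding attached. scVI models raw counts, so avoid passing normalized or log-transformed values.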

#### Nextflow Pipelines
Run nf-core bioinformatics pipelines on local or public GEO/SRA sequencing data:
- **rnaseq** — Gene expression and differential expression
- **sarek** — Germline and somatic variant calling (WGS/WES)
- **atacseq** — Chromatin accessibility analysis
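
Each pipeline takes a samplesheet describing the input reads. As a rough sketch for local data and `rnaseq`, the helpers below write that CSV and assemble the launch command. The `_R1`/`_R2` file naming, the Docker profile, the `GRCh38` genome key, and both helper names are assumptions; check the nf-core/rnaseq usage docs for the version you run.

```python
import csv
from pathlib import Path

# Assumed naming convention: <sample>_R1.fastq.gz and <sample>_R2.fastq.gz
R1_SUFFIX, R2_SUFFIX = "_R1.fastq.gz", "_R2.fastq.gz"


def write_samplesheet(fastq_dir: Path, out_csv: Path) -> int:
    """Hypothetical helper: write an rnaseq samplesheet and return the row count."""
    read1_files = sorted(fastq_dir.glob(f"*{R1_SUFFIX}"))
    with out_csv.open("w", newline="") as handle:
        writer = csv.writer(handle)
        writer.writerow(["sample", "fastq_1", "fastq_2", "strandedness"])
        for r1 in read1_files:
            sample = r1.name[: -len(R1_SUFFIX)]
            r2 = r1.with_name(sample + R2_SUFFIX)
            # Leave fastq_2 empty for single-end samples
            mate = str(r2.resolve()) if r2.exists() else ""
            writer.writerow([sample, str(r1.resolve()), mate, "auto"])
    return len(read1_files)


def rnaseq_command(samplesheet: Path, outdir: Path) -> list:
    """Hypothetical helper: build the argument list (profile and genome are assumptions)."""
    return [
        "nextflow", "run", "nf-core/rnaseq",
        "-profile", "docker",
        "--input", str(samplesheet),
        "--outdir", str(outdir),
        "--genome", "GRCh38",
    ]
```

The command list can be passed to `subprocess.run(..., check=True)`. Adding `-r <version>` pins the pipeline release so runs stay reproducible.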

#### Instrument Data to Allotrope
Convert laboratory instrument output files (PDF, CSV, Excel, TXT) to Allotrope Simple Model (ASM) format. Supports 40+ instrument types, including cell counters, spectrophotometers, plate readers, qPCR instruments, and chromatography systems.
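
The general idea is to turn flat instrument rows into nested JSON where each measurement carries an explicit unit. This simplified sketch shows that shape for a plate reader export. The CSV columns, values, and output keys are illustrative assumptions: the result is ASM-like, not a schema-valid ASM document or the skill's actual output.

```python
import csv
import io
import json

# Toy plate reader export (columns and values are made up)
RAW_CSV = """well,sample,absorbance_mAU
A1,blank,45.0
A2,sample_1,812.5
"""


def to_asm_like(raw_csv: str) -> dict:
    """Hypothetical converter: one measurement entry per CSV row."""
    measurements = [
        {
            # Key names are simplified assumptions, not the full ASM schema
            "sample document": {
                "sample identifier": row["sample"],
                "location identifier": row["well"],
            },
            # Pair the numeric value with its unit so it is unambiguous downstream
            "absorbance": {"value": float(row["absorbance_mAU"]), "unit": "mAU"},
        }
        for row in csv.DictReader(io.StringIO(raw_csv))
    ]
    return {"measurement aggregate document": {"measurement document": measurements}}


print(json.dumps(to_asm_like(RAW_CSV), indent=2))
```

A real conversion would also need instrument and run metadata, plus validation against the ASM schema for the technique.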

#### Scientific Problem Selection
Systematic approach to choosing research problems, based on Fischbach & Walsh's framework. Includes 9 component skills covering ideation, risk assessment, optimization, decision trees, adversity planning, and synthesis.

## Getting Started

```bash
# Install the plugin (slash command: enter it in Claude Code, not in your shell)
/install anthropics/knowledge-work-plugins bio-research

# List the available tools
/start
```

## Common Workflows

**Literature Review**
Search `~~literature` for papers, access full text through `~~journal access`, and create figures with `~~scientific illustration`.

**Single-Cell Analysis**
Run QC on scRNA-seq data, then use scvi-tools for integration, batch correction, and cell type annotation.

**Sequencing Pipeline**
Download public data from GEO/SRA, run nf-core pipelines (RNA-seq, variant calling, ATAC-seq), and verify outputs.
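
One possible way to chain these steps for RNA-seq is sketched here. It assumes nf-core/fetchngs handles the download (the plugin may use a different route), `ids.csv` lists one accession per line, Docker is available, and the genome key is `GRCh38`; the helper names and directory layout are hypothetical.

```python
import subprocess
from pathlib import Path


def pipeline_steps(ids_file: Path, workdir: Path) -> list:
    """Hypothetical helper: return the download and analysis commands in order."""
    fetch_dir, results_dir = workdir / "fetch", workdir / "rnaseq"
    # Assumption: fetchngs downloads reads and writes an rnaseq-ready samplesheet
    fetch = ["nextflow", "run", "nf-core/fetchngs", "-profile", "docker",
             "--input", str(ids_file), "--nf_core_pipeline", "rnaseq",
             "--outdir", str(fetch_dir)]
    # Assumption: samplesheet location inside the fetchngs output directory
    samplesheet = fetch_dir / "samplesheet" / "samplesheet.csv"
    analyze = ["nextflow", "run", "nf-core/rnaseq", "-profile", "docker",
               "--input", str(samplesheet), "--genome", "GRCh38",
               "--outdir", str(results_dir)]
    return [fetch, analyze]


def has_qc_report(results_dir: Path) -> bool:
    """Hypothetical check: a non-empty MultiQC report exists under results_dir."""
    return any(p.stat().st_size > 0 for p in results_dir.rglob("multiqc_report.html"))


def run_all(ids_file: Path, workdir: Path) -> bool:
    """Run each step, stopping on the first failure, then check for the report."""
    for command in pipeline_steps(ids_file, workdir):
        subprocess.run(command, check=True)
    return has_qc_report(workdir / "rnaseq")
```

Calling `run_all(Path("ids.csv"), Path("work"))` runs both pipelines in sequence. Finding the report only confirms the run finished, so review its metrics before trusting the results.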

**Drug Discovery**
Search `~~chemical database` for bioactive compounds, prioritize targets with `~~drug targets`, and review trial data through `~~clinical trials`.

**Research Strategy**
Pitch a new idea, troubleshoot a stuck project, or evaluate strategic decisions using the scientific problem selection framework.

## License

Skills are licensed under Apache 2.0. MCP servers are provided by their respective authors; see each server's documentation for terms.
